# CLAUDE.md

## Common Commands

### Development Commands

- Build/Type check: `bun run typecheck`
- Format code: `bun run format`
- Check formatting: `bun run format:check`
- Run tests: `bun test`
- Install dependencies: `bun install`

### Action Testing

- Test the action locally: `./test-local.sh`
- Run a single test file: `bun test test/prepare-prompt.test.ts`

## Architecture Overview

This GitHub Action runs Claude Code within GitHub workflows. Its core components and key design patterns are listed below.

### Core Components

1. **Action Definition** (`action.yml`): Defines inputs, outputs, and the composite action steps
2. **Prompt Preparation and Execution** (`src/index.ts`): Prepares the prompt and runs Claude Code with the specified arguments

### Key Design Patterns

- Uses the Bun runtime for development and execution
- Streams execution logs in JSON format
- Orchestrates multiple steps with the composite action pattern
- Stays provider-agnostic, supporting the Anthropic API, AWS Bedrock, and Google Vertex AI
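
The JSON streaming pattern can be sketched as follows, assuming the stream is newline-delimited JSON (one object per line). The `JsonLineCollector` class and the sample `type` fields are hypothetical and not taken from this codebase.

```typescript
// Hypothetical collector, assuming one JSON object per line.
class JsonLineCollector {
  private buffer = "";
  private readonly events: unknown[] = [];

  // A chunk may end mid-line, so keep the trailing fragment for the next call.
  push(chunk: string): void {
    this.buffer += chunk;
    const lines = this.buffer.split("\n");
    this.buffer = lines.pop() ?? "";
    for (const line of lines) {
      this.parseLine(line);
    }
  }

  // Parse any final line that lacked a trailing newline and return all events.
  end(): unknown[] {
    this.parseLine(this.buffer);
    this.buffer = "";
    return this.events;
  }

  private parseLine(line: string): void {
    if (line.trim() !== "") {
      this.events.push(JSON.parse(line));
    }
  }
}

// The second object is split across two chunks; the fields are made up.
const collector = new JsonLineCollector();
collector.push('{"type":"start"}\n{"type":');
collector.push('"end"}');
const events = collector.end();
console.log(JSON.stringify(events)); // [{"type":"start"},{"type":"end"}]
```

Buffering matters because process output arrives in arbitrary chunks that do not align with line boundaries.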

## Provider Authentication

1. **Anthropic API** (default): Requires an API key, passed via the `anthropic_api_key` input
2. **AWS Bedrock**: Uses OIDC authentication when `use_bedrock: true` is set
3. **Google Vertex AI**: Uses OIDC authentication when `use_vertex: true` is set
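
These selection rules can be sketched as a small function. The input names come from the list above; the `selectProvider` helper is hypothetical.

```typescript
type Provider = "anthropic" | "bedrock" | "vertex";

// Action inputs are always strings, so booleans arrive as "true" or "false".
interface ProviderInputs {
  anthropic_api_key?: string;
  use_bedrock?: string;
  use_vertex?: string;
}

// Hypothetical helper: picks a provider and checks its minimum requirement.
function selectProvider(inputs: ProviderInputs): Provider {
  const useBedrock = inputs.use_bedrock === "true";
  const useVertex = inputs.use_vertex === "true";

  // OIDC providers do not need an Anthropic API key.
  if (useBedrock) return "bedrock";
  if (useVertex) return "vertex";

  // Default provider: the API key is required.
  if (!inputs.anthropic_api_key) {
    throw new Error("anthropic_api_key is required for the Anthropic API");
  }
  return "anthropic";
}

console.log(selectProvider({ use_bedrock: "true" })); // bedrock
```

Comparing against the string `"true"` avoids treating the non-empty string `"false"` as enabled.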

## Testing Strategy

### Local Testing

- Use the `act` tool to run GitHub Actions workflows locally
- The `test-local.sh` script automates the local testing setup
- Local runs require the `ANTHROPIC_API_KEY` environment variable to be set
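
A rough sketch of the kind of preflight a local run involves: check for the key, then build the `act` command. The `buildActCommand` helper is hypothetical.

```typescript
// Hypothetical helper: validates the environment and returns an act command.
function buildActCommand(
  env: Record<string, string | undefined>,
  workflow: string,
): string[] {
  if (!env["ANTHROPIC_API_KEY"]) {
    throw new Error("ANTHROPIC_API_KEY must be set for local testing");
  }
  // -W selects the workflow file; -s with only a name makes act read the
  // secret's value from the environment.
  return ["act", "-W", workflow, "-s", "ANTHROPIC_API_KEY"];
}

// The full workflow test file and a placeholder key value.
const actCommand = buildActCommand(
  { ANTHROPIC_API_KEY: "placeholder" },
  ".github/workflows/test-base-action.yml",
);
console.log(actCommand.join(" "));
```

Passing the secret by name keeps its value out of the command line and shell history.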

### Test Structure

- Unit tests for configuration logic
- Integration tests for prompt preparation
- Full workflow tests in `.github/workflows/test-base-action.yml`

## Important Technical Details

- Writes execution logs as JSON to `/tmp/claude-execution-output.json`
- Enforces timeouts by wrapping execution in the `timeout` command
- Uses a strict TypeScript configuration with Bun-specific settings
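
The timeout wrapper can be sketched as below, assuming GNU coreutils `timeout`, which exits with status 124 when the time limit is reached. The helpers `withTimeout` and `classifyExit`, the 10-minute limit, and the wrapped command are hypothetical.

```typescript
// Hypothetical helper: prefixes a command with `timeout <seconds>s`.
function withTimeout(minutes: number, command: string[]): string[] {
  // `timeout 0` disables the limit, so reject non-positive values.
  if (!Number.isFinite(minutes) || minutes <= 0) {
    throw new Error("Timeout must be a positive number of minutes");
  }
  return ["timeout", `${minutes * 60}s`, ...command];
}

// Hypothetical helper: GNU timeout reports an expired limit as exit code 124.
function classifyExit(code: number): "success" | "timeout" | "failure" {
  if (code === 0) return "success";
  if (code === 124) return "timeout";
  return "failure";
}

// Assumed limit and command, for illustration only.
const wrapped = withTimeout(10, ["claude", "-p", "hello"]);
console.log(wrapped.join(" ")); // timeout 600s claude -p hello
```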
