# Contributing to Claude Code Base Action

Thank you for your interest in contributing to Claude Code Base Action! This document provides guidelines and instructions for contributing to the project.

## Getting Started

### Prerequisites

- [Bun](https://bun.sh/) runtime
- [Docker](https://www.docker.com/) (for running GitHub Actions locally)
- [act](https://github.com/nektos/act) (installed automatically by our test script)
- An Anthropic API key (for the integration tests)
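
One way to confirm the tools are installed is to look them up on your `PATH`. This is a minimal sketch, assuming the executables are named `bun` and `docker`; `check_prereqs` is a hypothetical helper, not part of the repository.

```bash
# Hypothetical helper: report each tool that is not on PATH.
# Returns 1 if at least one tool is missing, 0 otherwise.
check_prereqs() {
  local missing=0
  local tool
  for tool in "$@"; do
    if ! command -v "$tool" >/dev/null 2>&1; then
      echo "missing: $tool" >&2
      missing=1
    fi
  done
  return "$missing"
}

# Assumption: the executables are named bun and docker.
check_prereqs bun docker || echo "Install the missing tools before continuing." >&2
```

`act` is left out of the check because the test script installs it for you.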

### Setup

1. Fork the repository on GitHub and clone your fork:

   ```bash
   git clone https://github.com/your-username/claude-code-base-action.git
   cd claude-code-base-action
   ```

2. Install dependencies:

   ```bash
   bun install
   ```

3. Export your Anthropic API key in the shell where you will run the tests:

   ```bash
   export ANTHROPIC_API_KEY="your-api-key-here"
   ```
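
An `export` only lasts for the current shell session, so it can help to check the key before a test run. A minimal sketch follows; `has_api_key` is a hypothetical helper that only catches an unset key or the placeholder value and does not verify that the key is valid.

```bash
# Hypothetical helper: succeed only if ANTHROPIC_API_KEY is set to something
# other than the placeholder. The key itself is never printed.
has_api_key() {
  if [ -z "${ANTHROPIC_API_KEY:-}" ]; then
    echo "ANTHROPIC_API_KEY is not set" >&2
    return 1
  fi
  if [ "$ANTHROPIC_API_KEY" = "your-api-key-here" ]; then
    echo "ANTHROPIC_API_KEY still holds the placeholder value" >&2
    return 1
  fi
}
```

For example, `has_api_key && ./test-local.sh` skips the Docker run when the key is missing.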

## Development

### Available Scripts

- `bun test` - Run all tests
- `bun run typecheck` - Type check the code
- `bun run format` - Format code with Prettier
- `bun run format:check` - Check code formatting
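
The two formatting scripts can be combined so that files are rewritten only when the check fails. This is a small sketch, assuming `format:check` exits non-zero when it finds unformatted files; `format_if_needed` is a hypothetical helper.

```bash
# Hypothetical helper: run the formatter only when the check fails.
# Assumption: format:check exits non-zero on unformatted files.
format_if_needed() {
  if bun run format:check >/dev/null 2>&1; then
    echo "formatting ok"
  else
    bun run format
  fi
}
```

Run `format_if_needed` before committing so any formatting changes land in the same commit as your edits.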

## Testing

### Running Tests Locally

1. **Unit Tests**:

   ```bash
   bun test
   ```

2. **Integration Tests** (using GitHub Actions locally):

   ```bash
   ./test-local.sh
   ```

   This script:

   - Installs `act` if not present (requires Homebrew on macOS)
   - Runs the GitHub Action workflow locally using Docker
   - Requires your `ANTHROPIC_API_KEY` to be set

   On Apple Silicon Macs, the script automatically passes `--container-architecture linux/amd64` to `act`, so the containers run as amd64 rather than the host's arm64 and avoid architecture compatibility issues.
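
If you call `act` directly, you need to add the architecture flag yourself. The sketch below shows one way to detect Apple Silicon with `uname`; `act_arch_flags` is a hypothetical helper, and `test-local.sh` may do this differently.

```bash
# Hypothetical helper: print the extra act flag needed on Apple Silicon.
# The OS and architecture default to the current machine and can be overridden.
act_arch_flags() {
  local os="${1:-$(uname -s)}"
  local arch="${2:-$(uname -m)}"
  if [ "$os" = "Darwin" ] && [ "$arch" = "arm64" ]; then
    printf '%s\n' "--container-architecture linux/amd64"
  fi
}
```

Use it unquoted so the flag and its value become separate arguments: `act push $(act_arch_flags) --secret ANTHROPIC_API_KEY="$ANTHROPIC_API_KEY"`.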

## Pull Request Process

1. Create a new branch from `main`:

   ```bash
   git checkout -b feature/your-feature-name
   ```

2. Make your changes and commit them:

   ```bash
   git add .
   git commit -m "feat: add new feature"
   ```

3. Run the tests, the type check, and the formatting check:

   ```bash
   bun test
   bun run typecheck
   bun run format:check
   ```

4. Push your branch and create a Pull Request:

   ```bash
   git push origin feature/your-feature-name
   ```

5. Ensure all CI checks pass

6. Request review from maintainers
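
Step 3 can be automated with a Git `pre-push` hook, which aborts the push when it exits non-zero. This is an optional sketch rather than part of the project's workflow; `install_pre_push_hook` is a hypothetical helper, and it assumes hooks live in the default `.git/hooks` directory.

```bash
# Hypothetical helper: write a pre-push hook that runs the step 3 checks.
# Assumption: hooks live in .git/hooks. Any existing pre-push hook is overwritten.
install_pre_push_hook() {
  local hooks_dir="${1:-.git/hooks}"
  mkdir -p "$hooks_dir"
  cat > "$hooks_dir/pre-push" <<'EOF'
#!/bin/sh
# Stop at the first failing check so Git aborts the push.
set -e
bun test
bun run typecheck
bun run format:check
EOF
  chmod +x "$hooks_dir/pre-push"
}
```

Run `install_pre_push_hook` once from the repository root. The hook stays local to your clone and is not committed.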

## Action Development

### Testing Your Changes

When modifying the action:

1. Test locally with the test script:

   ```bash
   ./test-local.sh
   ```

2. Test in a real GitHub Actions workflow by:
   - Creating a test repository
   - Using your branch as the action source:
     ```yaml
     uses: your-username/claude-code-base-action@your-branch
     ```
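
A complete workflow for the test repository might look like the sketch below. The helper name `write_test_workflow`, the file name `test-action.yml`, the input names `prompt` and `anthropic_api_key`, and a repository secret named `ANTHROPIC_API_KEY` are all assumptions; check the action's `action.yml` for the actual inputs.

```bash
# Hypothetical helper: write a manually triggered workflow into a test repository.
write_test_workflow() {
  local repo_dir="$1"
  mkdir -p "$repo_dir/.github/workflows"
  # The quoted EOF stops the shell from expanding the GitHub expression below.
  cat > "$repo_dir/.github/workflows/test-action.yml" <<'EOF'
name: Test action branch
on: workflow_dispatch
jobs:
  test:
    runs-on: ubuntu-latest
    steps:
      - uses: actions/checkout@v4
      - uses: your-username/claude-code-base-action@your-branch
        with:
          # Assumed input names; confirm them in action.yml.
          prompt: "List the files in this repository"
          anthropic_api_key: ${{ secrets.ANTHROPIC_API_KEY }}
EOF
}
```

Run `write_test_workflow .` inside the test repository, replace the username and branch placeholders, and push to the default branch. The `workflow_dispatch` trigger lets you rerun the test from the Actions tab after each change to your branch.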

### Debugging

- Use `console.log` for debugging in development
- Check GitHub Actions logs for runtime issues
- Run `act` with the `-v` flag for verbose output:
  ```bash
  act push -v --secret ANTHROPIC_API_KEY="$ANTHROPIC_API_KEY"
  ```
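
Verbose output can be long, so it may be easier to send it to a file and show only the end on failure. A minimal sketch follows; the helper name `run_act_logged`, the log file name, and the 20-line tail are illustrative choices.

```bash
# Hypothetical helper: run act verbosely, keep the full log, and print the
# last lines only when the run fails. Returns act's exit code.
run_act_logged() {
  local log="${1:-${TMPDIR:-/tmp}/act-debug.log}"
  local rc=0
  act push -v --secret ANTHROPIC_API_KEY="$ANTHROPIC_API_KEY" >"$log" 2>&1 || rc=$?
  if [ "$rc" -ne 0 ]; then
    tail -n 20 "$log" >&2
  fi
  return "$rc"
}
```

The log defaults to a temporary directory so that `git add .` does not pick it up.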

## Common Issues

### Docker Issues

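Make sure Docker is running before using `act`. The following command lists running containers when the Docker daemon is up and fails with a connection error when it is not: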

```bash
docker ps
```
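
Docker can take a moment to accept connections after it starts, so you may want to poll that same command. This is a sketch only; `wait_for_docker` is a hypothetical helper and the default of 30 attempts is arbitrary.

```bash
# Hypothetical helper: retry docker ps once per second until it succeeds.
# The default of 30 attempts is an arbitrary choice.
wait_for_docker() {
  local tries="${1:-30}"
  while [ "$tries" -gt 0 ]; do
    if docker ps >/dev/null 2>&1; then
      return 0
    fi
    tries=$((tries - 1))
    sleep 1
  done
  echo "Docker is not responding" >&2
  return 1
}
```

For example, `wait_for_docker && ./test-local.sh` starts the integration tests only once Docker responds.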
