# ⚠️ This is a Mirror Repository

This repository is an automated mirror of the `base-action` directory from [anthropics/claude-code-action](https://github.com/anthropics/claude-code-action).

**Do not submit pull requests or issues to this repository.** Instead, please use the main repository:

- 🐛 [Report issues](https://github.com/anthropics/claude-code-action/issues)
- 🔧 [Submit pull requests](https://github.com/anthropics/claude-code-action/pulls)
- 📖 [View documentation](https://github.com/anthropics/claude-code-action#readme)

---
