# Claude Code Base Action

This GitHub Action runs [Claude Code](https://www.anthropic.com/claude-code) inside your GitHub Actions workflows. Use it as a building block for custom workflows on top of Claude Code.

If you only want to tag @claude in issues and PRs without building a custom workflow, [check out the Claude Code action and GitHub app](https://github.com/anthropics/claude-code-action).

## Trust model

This action is a thin wrapper that installs and runs Claude Code with the inputs you provide. It does **not** enforce any trust boundaries on its own. Running this action in a directory is equivalent to running Claude Code in that directory: Claude reads project-level configuration (`.claude/`, `CLAUDE.md`, `.mcp.json`, etc.) from the working directory, and the action's own setup steps run from there as well.

**The caller is responsible for ensuring the working directory and prompt are trusted.** If your workflow processes untrusted input (issues, fork pull requests, external comments), use [`anthropics/claude-code-action`](https://github.com/anthropics/claude-code-action) instead. It provides actor permission checks, restores project configuration from the base ref in PR contexts, and is the supported path for those scenarios.

See [Claude Code's security documentation](https://docs.anthropic.com/en/docs/claude-code/security) and the [GitHub Actions guidance on `pull_request_target`](https://securitylab.github.com/research/github-actions-preventing-pwn-requests/) for background.
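
As a minimal sketch of keeping both inputs trusted, the workflow below uses a manual trigger, checks out the default branch, and hard-codes the prompt. The workflow name, job name, and prompt are illustrative, and it assumes you trust the contents of your default branch.

```yaml
# Illustrative workflow: the names and prompt are placeholders.
name: Summarize repository

on:
  workflow_dispatch: # Manual trigger, available to users with write access

permissions:
  contents: read

jobs:
  summarize:
    runs-on: ubuntu-latest
    steps:
      # Assumption: the default branch is trusted, so its project config is too.
      - uses: actions/checkout@v6
        with:
          ref: ${{ github.event.repository.default_branch }}

      - uses: anthropics/claude-code-base-action@beta
        with:
          # Fixed prompt: no issue, comment, or PR text is interpolated.
          prompt: "Summarize the repository structure"
          claude_args: '--allowedTools "Read,Glob,Grep"'
          anthropic_api_key: ${{ secrets.ANTHROPIC_API_KEY }}
```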

## Usage

Add one of the following steps to a job in your workflow file:

```yaml
# Using a direct prompt
- name: Run Claude Code with direct prompt
  uses: anthropics/claude-code-base-action@beta
  with:
    prompt: "Your prompt here"
    claude_args: '--allowedTools "Bash(git:*),Read,Glob,Grep"'
    anthropic_api_key: ${{ secrets.ANTHROPIC_API_KEY }}

# Or using a prompt from a file
- name: Run Claude Code with prompt file
  uses: anthropics/claude-code-base-action@beta
  with:
    prompt_file: "/path/to/prompt.txt"
    claude_args: '--allowedTools "Bash(git:*),Read,Glob,Grep"'
    anthropic_api_key: ${{ secrets.ANTHROPIC_API_KEY }}

# Or limiting the conversation turns
- name: Run Claude Code with limited turns
  uses: anthropics/claude-code-base-action@beta
  with:
    prompt: "Your prompt here"
    claude_args: |
      --allowedTools "Bash(git:*),Read,Glob,Grep"
      --max-turns 5
    anthropic_api_key: ${{ secrets.ANTHROPIC_API_KEY }}

# Using custom system prompts
- name: Run Claude Code with custom system prompt
  uses: anthropics/claude-code-base-action@beta
  with:
    prompt: "Build a REST API"
    claude_args: |
      --system-prompt "You are a senior backend engineer. Focus on security, performance, and maintainability."
      --allowedTools "Bash(git:*),Read,Glob,Grep"
    anthropic_api_key: ${{ secrets.ANTHROPIC_API_KEY }}

# Or appending to the default system prompt
- name: Run Claude Code with appended system prompt
  uses: anthropics/claude-code-base-action@beta
  with:
    prompt: "Create a database schema"
    claude_args: |
      --append-system-prompt "After writing code, be sure to code review yourself."
      --allowedTools "Bash(git:*),Read,Glob,Grep"
    anthropic_api_key: ${{ secrets.ANTHROPIC_API_KEY }}

# Using custom environment variables
- name: Run Claude Code with custom environment variables
  uses: anthropics/claude-code-base-action@beta
  with:
    prompt: "Deploy to staging environment"
    settings: |
      {
        "env": {
          "ENVIRONMENT": "staging",
          "API_URL": "https://api-staging.example.com",
          "DEBUG": "true"
        }
      }
    claude_args: '--allowedTools "Bash(git:*),Read,Glob,Grep"'
    anthropic_api_key: ${{ secrets.ANTHROPIC_API_KEY }}

# Using fallback model for handling API errors
- name: Run Claude Code with fallback model
  uses: anthropics/claude-code-base-action@beta
  with:
    prompt: "Review and fix TypeScript errors"
    claude_args: |
      --model "claude-opus-4-1-20250805"
      --fallback-model "claude-sonnet-4-20250514"
      --allowedTools "Bash(git:*),Read,Glob,Grep"
    anthropic_api_key: ${{ secrets.ANTHROPIC_API_KEY }}

# Using OAuth token instead of API key
- name: Run Claude Code with OAuth token
  uses: anthropics/claude-code-base-action@beta
  with:
    prompt: "Update dependencies"
    claude_args: '--allowedTools "Bash(git:*),Read,Glob,Grep"'
    claude_code_oauth_token: ${{ secrets.CLAUDE_CODE_OAUTH_TOKEN }}
```

### Workload Identity Federation

Instead of a static API key or OAuth token, you can authenticate via [Workload Identity Federation](https://platform.claude.com/docs/en/manage-claude/workload-identity-federation): the action fetches the workflow's GitHub OIDC token and the Claude Code CLI exchanges it for a short-lived access token. This requires the `id-token: write` permission on the job:

```yaml
permissions:
  contents: read
  id-token: write

steps:
  - name: Run Claude Code with workload identity federation
    uses: anthropics/claude-code-base-action@beta
    with:
      prompt: "Your prompt here"
      anthropic_federation_rule_id: fdrl_xxxxxxxxxxxx
      anthropic_organization_id: 00000000-0000-0000-0000-000000000000
      anthropic_service_account_id: svac_xxxxxxxxxxxx
```

Do not set `anthropic_api_key` or `claude_code_oauth_token` alongside the federation inputs. A static credential takes precedence, so federation would not be used.

## Inputs

| Input                            | Description                                                                                                             | Required | Default       |
| -------------------------------- | ----------------------------------------------------------------------------------------------------------------------- | -------- | ------------- |
| `prompt`                         | The prompt to send to Claude Code                                                                                       | No\*     | `''`          |
| `prompt_file`                    | Path to a file containing the prompt to send to Claude Code                                                             | No\*     | `''`          |
| `settings`                       | Claude Code settings as a JSON string or path to a settings JSON file                                                   | No       | `''`          |
| `claude_args`                    | Additional arguments to pass directly to the Claude CLI                                                                 | No       | `''`          |
| `anthropic_api_key`              | Anthropic API key for direct Anthropic API authentication                                                               | No       | `''`          |
| `claude_code_oauth_token`        | Claude Code OAuth token as an alternative to an Anthropic API key                                                       | No       | `''`          |
| `anthropic_federation_rule_id`   | Workload identity federation rule ID (fdrl\_...). Requires `id-token: write` permission                                 | No       | `''`          |
| `anthropic_organization_id`      | Anthropic organization UUID used for workload identity federation                                                       | No       | `''`          |
| `anthropic_service_account_id`   | Service account ID (svac\_...) the federated token acts as                                                              | No       | `''`          |
| `anthropic_workspace_id`         | Workspace ID (wrkspc\_...) for federation                                                                               | No       | `''`          |
| `anthropic_oidc_audience`        | Audience for the GitHub OIDC token request                                                                              | No       | `''`          |
| `use_bedrock`                    | Use Amazon Bedrock with OIDC authentication                                                                             | No       | `'false'`     |
| `use_vertex`                     | Use Google Vertex AI with OIDC authentication                                                                           | No       | `'false'`     |
| `use_foundry`                    | Use Microsoft Foundry with OIDC authentication                                                                          | No       | `'false'`     |
| `use_node_cache`                 | Enable Node.js dependency caching for projects with lock files                                                          | No       | `'false'`     |
| `path_to_claude_code_executable` | Path to a custom Claude Code executable. A name without a slash is looked up on `PATH` only                             | No       | `''`          |
| `path_to_bun_executable`         | Path to a custom Bun executable                                                                                         | No       | `''`          |
| `show_full_output`               | Show full JSON output (⚠️ May expose secrets - see [security docs](../docs/security.md#️-full-output-security-warning)) | No       | `'false'`\*\* |
| `plugins`                        | Newline-separated Claude Code plugin names to install                                                                   | No       | `''`          |
| `plugin_marketplaces`            | Newline-separated plugin marketplace Git URLs to install                                                                | No       | `''`          |

\*Either `prompt` or `prompt_file` must be provided, but not both.

\*\*`show_full_output` is automatically enabled when GitHub Actions debug mode is active. See [security documentation](../docs/security.md#️-full-output-security-warning) for important security considerations.
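
The `plugins` and `plugin_marketplaces` inputs take one entry per line, which maps naturally onto a YAML block scalar. The sketch below uses a hypothetical marketplace URL and hypothetical plugin names, and assumes plugins are referenced as `plugin@marketplace`.

```yaml
- name: Run Claude Code with plugins
  uses: anthropics/claude-code-base-action@beta
  with:
    prompt: "Your prompt here"
    # Hypothetical marketplace URL; replace with your own.
    plugin_marketplaces: |
      https://github.com/example-org/example-marketplace.git
    # Hypothetical plugin names; the plugin@marketplace form is an assumption.
    plugins: |
      first-plugin@example-marketplace
      second-plugin@example-marketplace
    anthropic_api_key: ${{ secrets.ANTHROPIC_API_KEY }}
```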

## Outputs

| Output              | Description                                                                                       |
| ------------------- | ------------------------------------------------------------------------------------------------- |
| `conclusion`        | Execution status of Claude Code ('success' or 'failure')                                          |
| `execution_file`    | Path to the JSON file containing the Claude Code execution log                                    |
| `structured_output` | JSON string containing structured output fields when `--json-schema` is provided in `claude_args` |
| `session_id`        | The Claude Code session ID that can be used with `--resume` to continue this conversation         |
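
One way to combine these outputs is to gate a follow-up step on `conclusion` and pass `session_id` to `--resume`. This sketch assumes both steps run in the same job, so the session data is still on the runner; the step ID and prompts are illustrative.

```yaml
- name: Plan the change
  id: plan # Illustrative step ID
  uses: anthropics/claude-code-base-action@beta
  with:
    prompt: "List the modules that lack tests"
    claude_args: '--allowedTools "Read,Glob,Grep"'
    anthropic_api_key: ${{ secrets.ANTHROPIC_API_KEY }}

# Assumption: same job, so the earlier session is available on this runner.
- name: Continue the same conversation
  if: steps.plan.outputs.conclusion == 'success'
  uses: anthropics/claude-code-base-action@beta
  with:
    prompt: "Rank those modules by risk"
    claude_args: |
      --resume ${{ steps.plan.outputs.session_id }}
      --allowedTools "Read,Glob,Grep"
    anthropic_api_key: ${{ secrets.ANTHROPIC_API_KEY }}
```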

## Environment Variables

The following environment variable configures the action:

| Variable       | Description                                           | Default |
| -------------- | ----------------------------------------------------- | ------- |
| `NODE_VERSION` | Node.js version to use (e.g., '18.x', '20.x', '22.x') | '18.x'  |

Example usage:

```yaml
- name: Run Claude Code with Node.js 20
  uses: anthropics/claude-code-base-action@beta
  env:
    NODE_VERSION: "20.x"
  with:
    prompt: "Your prompt here"
    anthropic_api_key: ${{ secrets.ANTHROPIC_API_KEY }}
```

## Custom Environment Variables

You can pass custom environment variables to Claude Code through the `env` object in `settings`:

```yaml
- name: Deploy with custom environment
  uses: anthropics/claude-code-base-action@beta
  with:
    prompt: "Deploy the application to the staging environment"
    settings: |
      {
        "env": {
          "ENVIRONMENT": "staging",
          "API_BASE_URL": "https://api-staging.example.com",
          "DATABASE_URL": "${{ secrets.STAGING_DB_URL }}",
          "DEBUG": "true",
          "LOG_LEVEL": "debug"
        }
      }
    claude_args: '--allowedTools "Bash(git:*),Read,Glob,Grep"'
    anthropic_api_key: ${{ secrets.ANTHROPIC_API_KEY }}
```

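The `settings` input accepts either inline JSON or a path to a settings JSON file. Values in the `env` object are available during the Claude Code session. Inline JSON can reference GitHub secrets with `${{ secrets.NAME }}` expressions, which GitHub evaluates in the workflow file but not in a separate settings file.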
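
Secrets are substituted as plain text, so a value containing a quote or backslash can break the inline JSON. A minimal sketch of one workaround, reusing the `STAGING_DB_URL` secret, is to let the GitHub Actions `toJSON()` function quote and escape the value:

```yaml
- name: Deploy with an escaped secret
  uses: anthropics/claude-code-base-action@beta
  with:
    prompt: "Deploy the application to the staging environment"
    # toJSON() emits the surrounding quotes itself, so none are written here.
    settings: |
      {
        "env": {
          "DATABASE_URL": ${{ toJSON(secrets.STAGING_DB_URL) }}
        }
      }
    anthropic_api_key: ${{ secrets.ANTHROPIC_API_KEY }}
```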

## Using Settings Configuration

You can provide Claude Code settings in two ways:

### Option 1: Settings Configuration File

Provide a path to a JSON file containing Claude Code settings:

```yaml
- name: Run Claude Code with settings file
  uses: anthropics/claude-code-base-action@beta
  with:
    prompt: "Your prompt here"
    settings: "path/to/settings.json"
    claude_args: '--allowedTools "Bash(git:*),Read,Glob,Grep"'
    anthropic_api_key: ${{ secrets.ANTHROPIC_API_KEY }}
```

### Option 2: Inline Settings Configuration

Provide the settings configuration directly as a JSON string:

```yaml
- name: Run Claude Code with inline settings
  uses: anthropics/claude-code-base-action@beta
  with:
    prompt: "Your prompt here"
    settings: |
      {
        "model": "claude-opus-4-1-20250805",
        "env": {
          "DEBUG": "true",
          "API_URL": "https://api.example.com"
        },
        "permissions": {
          "allow": ["Bash", "Read"],
          "deny": ["WebFetch"]
        },
        "hooks": {
          "PreToolUse": [{
            "matcher": "Bash",
            "hooks": [{
              "type": "command",
              "command": "echo Running bash command..."
            }]
          }]
        }
      }
    claude_args: '--allowedTools "Bash(git:*),Read,Glob,Grep"'
    anthropic_api_key: ${{ secrets.ANTHROPIC_API_KEY }}
```

Both forms support all Claude Code settings options, including:

- `model`: Override the default model
- `env`: Environment variables for the session
- `permissions`: Tool usage permissions
- `hooks`: Pre/post tool execution hooks
- `includeCoAuthoredBy`: Include a co-authored-by line in git commits

**Note**: The `enableAllProjectMcpServers` setting is always set to `true` by this action to ensure MCP servers work correctly.
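
In practice, servers declared in the checked-out project's `.mcp.json` should be approved without a `--mcp-config` flag, so that file needs to be trusted. The sketch below assumes the repository has a `.mcp.json` defining a server called `server-name` with a tool called `custom_tool`; both names are placeholders.

```yaml
# Assumption: the repository root contains a trusted .mcp.json.
- uses: actions/checkout@v6

- name: Run Claude Code with project MCP servers
  uses: anthropics/claude-code-base-action@beta
  with:
    prompt: "Use the project's MCP tool"
    # Placeholder names in the form mcp__<server>__<tool>.
    claude_args: '--allowedTools "Read,mcp__server-name__custom_tool"'
    anthropic_api_key: ${{ secrets.ANTHROPIC_API_KEY }}
```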

## Using MCP Config

You can provide MCP configuration in two ways:

### Option 1: MCP Configuration File

Provide a path to a JSON file containing MCP configuration:

```yaml
- name: Run Claude Code with MCP config file
  uses: anthropics/claude-code-base-action@beta
  with:
    prompt: "Your prompt here"
    claude_args: |
      --mcp-config "path/to/mcp-config.json"
      --allowedTools "Bash(git:*),Read,Glob,Grep"
    anthropic_api_key: ${{ secrets.ANTHROPIC_API_KEY }}
```

### Option 2: Inline MCP Configuration

Provide the MCP configuration directly as a JSON string:

```yaml
- name: Run Claude Code with inline MCP config
  uses: anthropics/claude-code-base-action@beta
  with:
    prompt: "Your prompt here"
    claude_args: >-
      --mcp-config '{"mcpServers":{"server-name":{"command":"node","args":["./server.js"],"env":{"API_KEY":"your-api-key"}}}}'
      --allowedTools "Bash(git:*),Read,Glob,Grep"
    anthropic_api_key: ${{ secrets.ANTHROPIC_API_KEY }}
```

The MCP config file should follow this format:

```json
{
  "mcpServers": {
    "server-name": {
      "command": "node",
      "args": ["./server.js"],
      "env": {
        "API_KEY": "your-api-key"
      }
    }
  }
}
```
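
If the server needs a real credential, one option is to generate this file at run time rather than committing the key. This sketch assumes `jq` is available on the runner and uses a hypothetical secret named `MCP_API_KEY`.

```yaml
- name: Write MCP config
  env:
    MCP_API_KEY: ${{ secrets.MCP_API_KEY }} # Hypothetical secret name
  run: |
    # Assumption: jq is installed. --arg JSON-escapes the secret value.
    jq -n --arg key "$MCP_API_KEY" \
      '{mcpServers: {"server-name": {command: "node", args: ["./server.js"], env: {API_KEY: $key}}}}' \
      > "$RUNNER_TEMP/mcp-config.json"

- name: Run Claude Code with generated MCP config
  uses: anthropics/claude-code-base-action@beta
  with:
    prompt: "Your prompt here"
    claude_args: |
      --mcp-config "${{ runner.temp }}/mcp-config.json"
      --allowedTools "Bash(git:*),Read,Glob,Grep"
    anthropic_api_key: ${{ secrets.ANTHROPIC_API_KEY }}
```

Writing to the runner's temp directory keeps the generated file out of the checked-out working tree.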

You can combine `--mcp-config` with other `claude_args` flags such as `--allowedTools`:

```yaml
# Using multiple inputs together
- name: Run Claude Code with MCP and custom tools
  uses: anthropics/claude-code-base-action@beta
  with:
    prompt: "Access the custom MCP server and use its tools"
    claude_args: |
      --mcp-config "mcp-config.json"
      --allowedTools "Bash(git:*),Read,mcp__server-name__custom_tool"
    anthropic_api_key: ${{ secrets.ANTHROPIC_API_KEY }}
```

## Example: PR Code Review

```yaml
name: Claude Code Review

on:
  pull_request:
    types: [opened, synchronize]

jobs:
  code-review:
    runs-on: ubuntu-latest
    permissions:
      contents: read
      pull-requests: write # Needed to post the review comment
    steps:
      - name: Checkout code
        uses: actions/checkout@v6
        with:
          fetch-depth: 0

      - name: Run Code Review with Claude
        id: code-review
        uses: anthropics/claude-code-base-action@beta
        with:
          prompt: "Review the PR changes. Focus on code quality, potential bugs, and performance issues. Suggest improvements where appropriate. Write your review as markdown text."
          claude_args: '--allowedTools "Bash(git diff --name-only HEAD~1),Bash(git diff HEAD~1),Read,Glob,Grep,Write"'
          anthropic_api_key: ${{ secrets.ANTHROPIC_API_KEY }}

      - name: Extract and Comment PR Review
        if: steps.code-review.outputs.conclusion == 'success'
        uses: actions/github-script@v7
        with:
          github-token: ${{ secrets.GITHUB_TOKEN }}
          script: |
            const fs = require('fs');
            const executionFile = '${{ steps.code-review.outputs.execution_file }}';
            const executionLog = JSON.parse(fs.readFileSync(executionFile, 'utf8'));

            // Extract the review content from the execution log.
            // The SDK writes top-level events with `type`; assistant text is nested
            // under `message.content`.
            let review = '';

            // Prefer the final result event when it is available.
            for (let i = executionLog.length - 1; i >= 0; i--) {
              const entry = executionLog[i];
              if (entry?.type === 'result' && typeof entry.result === 'string') {
                review = entry.result;
                break;
              }
            }

            // Fallback to the last assistant text block if no result event was written.
            if (!review) {
              for (let i = executionLog.length - 1; i >= 0; i--) {
                const entry = executionLog[i];
                if (entry?.type !== 'assistant' || !Array.isArray(entry.message?.content)) {
                  continue;
                }

                review = entry.message.content
                  .filter((block) => block?.type === 'text' && typeof block.text === 'string')
                  .map((block) => block.text)
                  .join('\n');

                if (review) {
                  break;
                }
              }
            }

            if (review) {
              await github.rest.issues.createComment({
                issue_number: context.issue.number,
                owner: context.repo.owner,
                repo: context.repo.repo,
                body: "## Claude Code Review\n\n" + review + "\n\n*Generated by Claude Code*"
              });
            }
```

For typed automation output, prefer passing `--json-schema` in `claude_args`
and reading `steps.<id>.outputs.structured_output` instead of parsing the full
execution log.
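
A minimal sketch of that pattern follows. The step ID, the schema, and its `needs_changelog` and `reason` fields are hypothetical; `fromJSON()` is the standard GitHub Actions expression function.

```yaml
- name: Check for a missing changelog entry
  id: triage # Illustrative step ID
  uses: anthropics/claude-code-base-action@beta
  with:
    prompt: "Decide whether the latest commit needs a changelog entry"
    # Hypothetical schema: adjust the fields to your workflow.
    claude_args: >-
      --json-schema '{"type":"object","properties":{"needs_changelog":{"type":"boolean"},"reason":{"type":"string"}},"required":["needs_changelog","reason"]}'
      --allowedTools "Bash(git:*),Read"
    anthropic_api_key: ${{ secrets.ANTHROPIC_API_KEY }}

- name: Report the result
  # Check for an empty output first so fromJSON() is not called on ''.
  if: steps.triage.outputs.structured_output != '' && fromJSON(steps.triage.outputs.structured_output).needs_changelog
  env:
    REASON: ${{ fromJSON(steps.triage.outputs.structured_output).reason }}
  run: |
    echo "Changelog entry needed: $REASON"
```

Passing `reason` through `env` instead of interpolating it into `run` keeps model-generated text from being parsed as shell code.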

Check out additional examples in [`./examples`](./examples).

## Using Cloud Providers

You can authenticate with Claude using any of these methods:

1. Direct Anthropic API (default) - requires an API key, an OAuth token, or workload identity federation
2. Amazon Bedrock - requires OIDC authentication
3. Google Vertex AI - requires OIDC authentication
4. Microsoft Foundry - uses OIDC authentication

**Note**:

- Bedrock and Vertex AI use OIDC authentication exclusively, so the job needs the `id-token: write` permission
- Amazon Bedrock automatically uses cross-region inference profiles for certain models
- For models served through a cross-region inference profile, you must be granted access to the Claude models in every region the profile uses
- The Bedrock API endpoint URL is constructed automatically from the `AWS_REGION` environment variable (e.g., `https://bedrock-runtime.us-west-2.amazonaws.com`)
- You can override the Bedrock API endpoint URL by setting the `ANTHROPIC_BEDROCK_BASE_URL` environment variable
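
For example, the endpoint override might be set on the step's `env`. The URL here is a hypothetical proxy, and the sketch assumes AWS credentials were configured in an earlier step.

```yaml
# Assumption: an earlier step configured AWS credentials via OIDC.
- name: Run Claude Code with a custom Bedrock endpoint
  uses: anthropics/claude-code-base-action@beta
  env:
    # Hypothetical endpoint; replaces the URL derived from AWS_REGION.
    ANTHROPIC_BEDROCK_BASE_URL: "https://bedrock-proxy.example.com"
  with:
    prompt: "Your prompt here"
    use_bedrock: "true"
    claude_args: "--model anthropic.claude-3-7-sonnet-20250219-v1:0"
```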

### Model Configuration

Use provider-specific model names based on your chosen provider:

```yaml
# For direct Anthropic API (default)
- name: Run Claude Code with Anthropic API
  uses: anthropics/claude-code-base-action@beta
  with:
    prompt: "Your prompt here"
    claude_args: "--model claude-3-7-sonnet-20250219"
    anthropic_api_key: ${{ secrets.ANTHROPIC_API_KEY }}

# For Amazon Bedrock (requires OIDC authentication)
- name: Configure AWS Credentials (OIDC)
  uses: aws-actions/configure-aws-credentials@v4
  with:
    role-to-assume: ${{ secrets.AWS_ROLE_TO_ASSUME }}
    aws-region: us-west-2

- name: Run Claude Code with Bedrock
  uses: anthropics/claude-code-base-action@beta
  with:
    prompt: "Your prompt here"
    claude_args: "--model anthropic.claude-3-7-sonnet-20250219-v1:0"
    use_bedrock: "true"

# For Google Vertex AI (requires OIDC authentication)
- name: Authenticate to Google Cloud
  uses: google-github-actions/auth@v2
  with:
    workload_identity_provider: ${{ secrets.GCP_WORKLOAD_IDENTITY_PROVIDER }}
    service_account: ${{ secrets.GCP_SERVICE_ACCOUNT }}

- name: Run Claude Code with Vertex AI
  uses: anthropics/claude-code-base-action@beta
  with:
    prompt: "Your prompt here"
    claude_args: "--model claude-3-7-sonnet@20250219"
    use_vertex: "true"
```
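
The `use_foundry` input likely follows the same shape. In this sketch the `azure/login` step, the secret names, the `ANTHROPIC_FOUNDRY_RESOURCE` variable, and the resource and deployment names are all assumptions; check them against your Foundry setup.

```yaml
# Assumption: OIDC login via azure/login; the secret names are hypothetical.
- name: Authenticate to Azure
  uses: azure/login@v2
  with:
    client-id: ${{ secrets.AZURE_CLIENT_ID }}
    tenant-id: ${{ secrets.AZURE_TENANT_ID }}
    subscription-id: ${{ secrets.AZURE_SUBSCRIPTION_ID }}

- name: Run Claude Code with Microsoft Foundry
  uses: anthropics/claude-code-base-action@beta
  env:
    # Assumption: this variable names the Foundry resource (placeholder value).
    ANTHROPIC_FOUNDRY_RESOURCE: "your-resource-name"
  with:
    prompt: "Your prompt here"
    claude_args: "--model your-deployment-name" # Placeholder
    use_foundry: "true"
```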

## Example: Using OIDC Authentication for AWS Bedrock

This example shows how to use OIDC authentication with AWS Bedrock:

```yaml
- name: Configure AWS Credentials (OIDC)
  uses: aws-actions/configure-aws-credentials@v4
  with:
    role-to-assume: ${{ secrets.AWS_ROLE_TO_ASSUME }}
    aws-region: us-west-2

- name: Run Claude Code with AWS OIDC
  uses: anthropics/claude-code-base-action@beta
  with:
    prompt: "Your prompt here"
    use_bedrock: "true"
    claude_args: |
      --model "anthropic.claude-3-7-sonnet-20250219-v1:0"
      --allowedTools "Bash(git:*),Read,Glob,Grep"
```
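
These steps omit the surrounding job. A minimal sketch of the full job is below; the job name is illustrative, and it assumes the IAM role trusts GitHub's OIDC provider for this repository.

```yaml
jobs:
  claude-bedrock: # Illustrative job name
    runs-on: ubuntu-latest
    permissions:
      contents: read
      id-token: write # Lets the job request a GitHub OIDC token
    steps:
      - uses: actions/checkout@v6

      # Assumption: the role's trust policy allows this repository.
      - uses: aws-actions/configure-aws-credentials@v4
        with:
          role-to-assume: ${{ secrets.AWS_ROLE_TO_ASSUME }}
          aws-region: us-west-2

      - uses: anthropics/claude-code-base-action@beta
        with:
          prompt: "Your prompt here"
          use_bedrock: "true"
          claude_args: "--model anthropic.claude-3-7-sonnet-20250219-v1:0"
```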

## Example: Using OIDC Authentication for GCP Vertex AI

This example shows how to use OIDC authentication with GCP Vertex AI:

```yaml
- name: Authenticate to Google Cloud
  uses: google-github-actions/auth@v2
  with:
    workload_identity_provider: ${{ secrets.GCP_WORKLOAD_IDENTITY_PROVIDER }}
    service_account: ${{ secrets.GCP_SERVICE_ACCOUNT }}

- name: Run Claude Code with GCP OIDC
  uses: anthropics/claude-code-base-action@beta
  with:
    prompt: "Your prompt here"
    use_vertex: "true"
    claude_args: |
      --model "claude-3-7-sonnet@20250219"
      --allowedTools "Bash(git:*),Read,Glob,Grep"
```
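
Vertex AI typically also needs a project and a region. This sketch assumes Claude Code reads them from `ANTHROPIC_VERTEX_PROJECT_ID` and `CLOUD_ML_REGION`, takes the project from the auth step's `project_id` output, and uses `us-east5` as a placeholder region.

```yaml
jobs:
  claude-vertex: # Illustrative job name
    runs-on: ubuntu-latest
    permissions:
      contents: read
      id-token: write # Lets the job request a GitHub OIDC token
    steps:
      - uses: actions/checkout@v6

      - id: auth
        uses: google-github-actions/auth@v2
        with:
          workload_identity_provider: ${{ secrets.GCP_WORKLOAD_IDENTITY_PROVIDER }}
          service_account: ${{ secrets.GCP_SERVICE_ACCOUNT }}

      - uses: anthropics/claude-code-base-action@beta
        env:
          # Assumption: these variables select the project and region.
          ANTHROPIC_VERTEX_PROJECT_ID: ${{ steps.auth.outputs.project_id }}
          CLOUD_ML_REGION: us-east5 # Placeholder region
        with:
          prompt: "Your prompt here"
          use_vertex: "true"
          claude_args: "--model claude-3-7-sonnet@20250219"
```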

## Security Best Practices

**⚠️ IMPORTANT: Never commit API keys directly to your repository! Always use GitHub Actions secrets.**

To securely use your Anthropic API key:

1. Add your API key as a repository secret:

   - Go to your repository's Settings
   - Navigate to "Secrets and variables" → "Actions"
   - Click "New repository secret"
   - Name it `ANTHROPIC_API_KEY`
   - Paste your API key as the value

2. Reference the secret in your workflow:
   ```yaml
   anthropic_api_key: ${{ secrets.ANTHROPIC_API_KEY }}
   ```

**Never do this:**

```yaml
# ❌ WRONG - Exposes your API key
anthropic_api_key: "sk-ant-..."
```

**Always do this:**

```yaml
# ✅ CORRECT - Uses GitHub secrets
anthropic_api_key: ${{ secrets.ANTHROPIC_API_KEY }}
```

This applies to all sensitive values, including API keys, access tokens, and credentials.
We also recommend using short-lived tokens whenever possible, for example through [Workload Identity Federation](#workload-identity-federation).

## License

This project is licensed under the MIT License. See the LICENSE file for details.
